# Summarization with Claude

Explore several techniques for using Claude to summarize and synthesize information from multiple sources.

## Contents

- `guide.ipynb`: Main tutorial notebook
- `data/`: Data files for examples and testing
- `evaluation/`: Evaluation scripts using Promptfoo

For evaluation instructions, see `evaluation/README.md`.
