
# Evaluations with Promptfoo

### A Note on This Evaluation Suite

1) Follow the instructions below, especially the prerequisites covering required packages.

2) Running the full eval suite may require higher-than-normal rate limits. Consider running only a subset of the tests in promptfoo.

3) Not every test will pass out of the box; we've designed the evaluation to be moderately challenging.

### Prerequisites

To use Promptfoo, you need Node.js and npm installed on your system. For installation instructions, follow [this guide](https://docs.npmjs.com/downloading-and-installing-node-js-and-npm).

You can install promptfoo with npm or run it directly with npx. In this guide, we use npx.

*Note: For this example, you do not need to run `npx promptfoo@latest init` because this directory already contains an initialized `promptfooconfig.yaml` file.*

For more details, see the [official docs](https://www.promptfoo.dev/docs/getting-started).

#### NOTE - Additional Deps
For this example, install the following Python dependencies so that our `custom_evals` run properly:

`pip install nltk rouge-score`
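
Before spending API calls on a run, it can help to confirm that these prerequisites are in place. Below is a minimal sketch of such a check; the helper names (`missing_packages`, `missing_tools`) are hypothetical and not part of this repository. It assumes you run it with the same Python interpreter that promptfoo will use.

```python
import importlib.util
import shutil

# pip package name -> import name (rouge-score is imported as rouge_score)
PYTHON_DEPS = {"nltk": "nltk", "rouge-score": "rouge_score"}
CLI_TOOLS = ["node", "npm", "npx"]


def missing_packages(deps: dict) -> list:
    """Hypothetical helper: return pip names whose module cannot be found."""
    return [
        pip_name
        for pip_name, module in deps.items()
        if importlib.util.find_spec(module) is None
    ]


def missing_tools(tools: list) -> list:
    """Hypothetical helper: return executables that are not on the PATH."""
    return [tool for tool in tools if shutil.which(tool) is None]


if __name__ == "__main__":
    print("Missing Python packages:", missing_packages(PYTHON_DEPS) or "none")
    print("Missing CLI tools:", missing_tools(CLI_TOOLS) or "none")
```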

### Getting Started

To get started, set the `ANTHROPIC_API_KEY` environment variable (plus any other keys required by the providers you selected), for example with `export ANTHROPIC_API_KEY=YOUR_API_KEY`.

Then, `cd` into the `evaluation` directory and run `npx promptfoo@latest eval -c promptfooconfig.yaml --output ../data/results.csv`.

Afterwards, you can view the results by running `npx promptfoo@latest view`.
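
If you are working under tight rate limits, a small wrapper can check the API key and run only part of the suite. This is a minimal sketch: `build_eval_command` and `run_eval` are hypothetical helpers, and the `--filter-first-n` and `--max-concurrency` flags are assumptions about your promptfoo version, so confirm them with `npx promptfoo@latest eval --help`.

```python
import os
import shlex
import subprocess


def build_eval_command(first_n=None, max_concurrency=None) -> list:
    """Hypothetical helper: assemble the eval command from this guide."""
    cmd = [
        "npx", "promptfoo@latest", "eval",
        "-c", "promptfooconfig.yaml",
        "--output", "../data/results.csv",
    ]
    if first_n is not None:
        # Assumed flag: run only the first N test cases
        cmd += ["--filter-first-n", str(first_n)]
    if max_concurrency is not None:
        # Assumed flag: cap the number of simultaneous API calls
        cmd += ["--max-concurrency", str(max_concurrency)]
    return cmd


def run_eval(**options) -> int:
    """Hypothetical helper: call from the evaluation directory."""
    if not os.environ.get("ANTHROPIC_API_KEY"):
        raise RuntimeError("Set ANTHROPIC_API_KEY before running the eval.")
    # Return the exit code instead of raising on a nonzero status
    return subprocess.run(build_eval_command(**options)).returncode


if __name__ == "__main__":
    # Dry run: print the command without calling the API
    print(shlex.join(build_eval_command(first_n=3, max_concurrency=1)))
```

Call `run_eval(first_n=3, max_concurrency=1)` to execute the command. The exit code is returned rather than raised because some tests are expected to fail.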

### How it Works

The `promptfooconfig.yaml` file is the heart of our evaluation setup. It defines several crucial sections:

Prompts:
- Prompts are imported from the `prompts.py` file.
- These prompts are designed to test various aspects of language model performance.
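
As a rough illustration of what a Python prompt can look like, here is a minimal sketch. It assumes promptfoo calls the function with a `context` dictionary whose `vars` entry holds the test case variables. The function name `bullet_summary`, the variable name `document`, and the prompt wording are hypothetical and are not copied from `prompts.py`.

```python
def bullet_summary(context: dict) -> str:
    """Hypothetical prompt function that builds a summarization prompt."""
    # Assumption: each test case defines a variable named "document"
    document = context["vars"]["document"]
    return (
        "Summarize the following document as a short list of bullet points.\n\n"
        f"<document>\n{document}\n</document>"
    )


if __name__ == "__main__":
    # Simulate the context that would be passed in for one test case
    print(bullet_summary({"vars": {"document": "Example text to summarize."}}))
```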


Providers:
- We configure different Claude versions and their settings here.
- This allows us to test across multiple models or with varying parameters (e.g., different `max_tokens` or effort settings).
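
To compare several models and settings, you need one provider entry per combination. The sketch below generates those entries as JSON, which YAML also accepts. The `anthropic:messages:<model>` ID format and the `id`, `label`, and `config` keys are assumptions about promptfoo's provider schema; the model names are placeholders and `provider_matrix` is a hypothetical helper.

```python
import itertools
import json


def provider_matrix(models: list, max_tokens_values: list) -> list:
    """Hypothetical helper: one provider entry per (model, max_tokens) pair."""
    return [
        {
            "id": f"anthropic:messages:{model}",  # assumed ID format
            "label": f"{model} (max_tokens={max_tokens})",
            "config": {"max_tokens": max_tokens},
        }
        for model, max_tokens in itertools.product(models, max_tokens_values)
    ]


if __name__ == "__main__":
    # MODEL_A and MODEL_B are placeholders for real Claude model names
    providers = provider_matrix(["MODEL_A", "MODEL_B"], [1024, 4096])
    print(json.dumps({"providers": providers}, indent=2))
```

Each added provider multiplies the number of API calls, so keep the matrix small if rate limits are a concern.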


Tests:
- Test cases can be defined directly in this file or imported from another one; here, they are imported from `tests.yaml`.
- These tests specify the inputs and expected outputs for our evaluations.
- Promptfoo offers various built-in test types (see the docs), or you can define your own. We use one built-in check (`contains`) and three custom evaluations:
    - `bleu_eval.py`: Implements the BLEU (Bilingual Evaluation Understudy) score, which measures the similarity between machine-generated text and reference texts.
    - `rouge_eval.py`: Implements the ROUGE (Recall-Oriented Understudy for Gisting Evaluation) score, which assesses the quality of summarization by comparing it to reference summaries.
    - `llm_eval.py`: Contains custom evaluation metrics that use a language model to assess aspects of the generated text, such as coherence, relevance, or factual accuracy.
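
To show the general shape of a custom evaluation, here is a minimal sketch that scores a summary with a simplified, hand-written ROUGE-1 F1 (unigram overlap, no stemming) rather than the `rouge-score` package. It is not the code in `rouge_eval.py`. It assumes promptfoo calls a `get_assert(output, context)` function that may return `pass`, `score`, and `reason`; the `reference` variable name and the 0.4 threshold are hypothetical.

```python
import re
from collections import Counter

THRESHOLD = 0.4  # hypothetical pass mark


def tokenize(text: str) -> list:
    """Lowercase the text and split it into word tokens."""
    return re.findall(r"\w+", text.lower())


def rouge1_f1(candidate: str, reference: str) -> float:
    """Simplified ROUGE-1 F1: harmonic mean of unigram precision and recall."""
    cand, ref = Counter(tokenize(candidate)), Counter(tokenize(reference))
    # Counter intersection clips each word at its smaller count
    overlap = sum((cand & ref).values())
    if overlap == 0:
        return 0.0
    precision = overlap / sum(cand.values())
    recall = overlap / sum(ref.values())
    return 2 * precision * recall / (precision + recall)


def get_assert(output: str, context: dict) -> dict:
    """Assumed promptfoo entry point for a Python assertion."""
    # Assumption: the test case stores its reference summary in "reference"
    score = rouge1_f1(output, context["vars"]["reference"])
    return {
        "pass": score >= THRESHOLD,
        "score": score,
        "reason": f"ROUGE-1 F1 = {score:.2f}",
    }
```

For example, scoring "the cat sat" against "the cat sat on the mat" gives precision 3/3 and recall 3/6, so F1 is about 0.67. Overlap metrics like this penalize valid paraphrases, which is one reason to pair them with a model-graded check.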

Output:
- This section specifies the format and location of evaluation results.
- Besides CSV, promptfoo supports other output formats, such as JSON, YAML, and HTML.
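
If you want a quick tally without opening the viewer, you could scan the CSV directly. This minimal sketch searches result cells for `[PASS]` or `[FAIL]` followed by a score in parentheses, the same pattern the summarization guide uses to read `data/results.csv`. The `tally_results` helper is hypothetical.

```python
import csv
import re
from collections import Counter
from pathlib import Path

# Long source documents can exceed the csv module's default field size limit
csv.field_size_limit(10_000_000)

RESULT_PATTERN = re.compile(r"\[(PASS|FAIL)\]\s*\((\d+\.\d+)\)")


def tally_results(lines) -> Counter:
    """Hypothetical helper: count cells by their status marker."""
    counts = Counter()
    for row in csv.reader(lines):
        for cell in row:
            # Result cells contain [PASS] or [FAIL] followed by a score in parentheses
            match = RESULT_PATTERN.search(cell)
            if match:
                counts[match.group(1).lower()] += 1
    return counts


if __name__ == "__main__":
    results = Path("../data/results.csv")
    if results.exists():
        with results.open(newline="", encoding="utf-8") as f:
            print(dict(tally_results(f)))
```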

### Overriding the Python binary

By default, promptfoo will run `python` in your shell. Make sure `python` points to the appropriate executable.

If a `python` binary is not present, you will see a `python: command not found` error.

To override the Python binary, set the `PROMPTFOO_PYTHON` environment variable. You may set it to a path (such as `/path/to/python3.11`) or to the name of an executable in your `PATH` (such as `python3.11`).
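
To see which interpreter this rule would pick on your machine, here is a minimal sketch that mirrors the lookup described above. It is an approximation, not promptfoo's own resolution logic, and both helper names are hypothetical.

```python
import os
import shutil
import sys


def resolve_python(env=None):
    """Hypothetical helper: return the interpreter path, or None if not found."""
    env = os.environ if env is None else env
    # Use the override if it is set; otherwise fall back to plain "python"
    name = env.get("PROMPTFOO_PYTHON") or "python"
    # shutil.which accepts either a path or a bare name on the PATH
    return shutil.which(name)


def env_with_current_python() -> dict:
    """Hypothetical helper: copy the environment and pin this interpreter."""
    return {**os.environ, "PROMPTFOO_PYTHON": sys.executable}


if __name__ == "__main__":
    print("Resolved interpreter:", resolve_python() or "not found")
```

Pointing `PROMPTFOO_PYTHON` at the interpreter where you installed `nltk` and `rouge-score` (for example, one inside a virtual environment) helps avoid import errors in the custom evaluations.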